<!-- Copyright 2026 Anthropic PBC -->
<!-- SPDX-License-Identifier: Apache-2.0 -->

> **Workshop materials. Not maintained and not accepting contributions.**

# StockPilot — Compose multi-agent systems with Skills and MCP

> Code with Claude 2026 · Workshop W5 · 45 min
>
> *MCP is the production data-access pattern. For this workshop, the data is
> CSVs uploaded to the Claude Managed Agents (CMA) sandbox: same lesson,
> simpler plumbing.*

You've inherited an inventory-management agent for an outdoor-gear retailer.
It grew over six months of production use: 12 tools, 3 hardcoded subagents,
a 402-line system prompt. Every piece was a reasonable decision when it was
added. The aggregate is the problem.

You're going to decompose it using Skills, code execution, and one
well-placed subagent, and run the result on Claude Managed Agents. You'll run
evals after each change and watch what flips.

## Setup

```bash
git clone https://github.com/anthropics/cwc-workshops && cd cwc-workshops/agent-decomposition
uv sync
cp .env.example .env                      # add your ANTHROPIC_API_KEY
uv run seed                               # generate the simulated inventory data (250 SKUs)
uv run evals --agent before               # full baseline — ~9 min, runs locally, no deploy needed
```

That last line runs all 12 tasks against the original agent on the raw
Messages API. Expect ~71%: F1 FAIL (exceeds the wall-clock budget), F2 FAIL
("confidence stated qualitatively"), F3 PASS-SLOW, R2 usually FAIL. Those are
the problems you're about to fix. Kick it off and read on while it runs.
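
To make the F2 failure concrete, here's a minimal sketch of the difference
between a qualitative and a numeric confidence. The function name and the
pattern are hypothetical; this is not the grader in `evals/`.

```python
import re
from typing import Optional

# Assumption: a numeric confidence is a percentage (82%) or a decimal (0.82)
# at most 20 non-digit characters after the word "confidence".
PATTERN = re.compile(r"confidence\D{0,20}?(\d{1,3}%|[01]\.\d+)", re.IGNORECASE)


def numeric_confidence(text: str) -> Optional[float]:
    """Hypothetical check: return the stated confidence, or None if there is no number."""
    match = PATTERN.search(text)
    if match is None:
        return None
    value = match.group(1)
    return float(value[:-1]) / 100 if value.endswith("%") else float(value)


print(numeric_confidence("Order 340 units, high confidence."))  # None
print(numeric_confidence("Order 340 units, confidence: 82%"))   # 0.82
```

A buyer can set a threshold on `0.82`; they can't on "high".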

## Deploy your agent to Claude Managed Agents

```bash
uv run deploy starter
```

This uploads the data CSVs, the legacy tool module, and the 5 skills, then
creates (or updates) your agent and environment. Takes ~20s. Output:

```
✓ uploaded 5 data files, 5 skills, 1 tool module
✓ agent: stockpilot-starter-c7797427  (agent_01Hxxx...)
✓ environment: stockpilot-env-c7797427  (env_01Hxxx...)
→ https://console.anthropic.com/managed-agents/agent_01Hxxx...
```

### Find it in the Console

Open the URL printed above. You'll see your agent's config: the system
prompt, the tool list, the attached skills. **`agents/starter/agent.py` is
the source; `deploy` pushes it here.**

### Run your first session

```bash
uv run stockpilot --agent starter "What's the stock for SKU-0042 at WH-EAST?"
```

Refresh the Console — a new session appears under your agent. **Click into
it.** You'll see the full transcript: every tool call, every Bash command
the agent ran in its sandbox, the skill files it loaded. This is your
debugging surface for the rest of the workshop.

### The iteration loop

1. `uv run evals --agent starter --task <subset>` BEFORE editing, to get the
   baseline
2. Edit `agents/starter/agent.py`
3. `uv run deploy starter` to update the agent config (~15s)
4. Re-run the same eval subset to see what flipped
5. Open the new session in the Console; read what the agent actually did

The eval CLI tells you PASS/FAIL. The Console shows you *why*.
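
"What flipped" is just a diff of two runs. A minimal sketch, assuming you've
reduced each run to a task-to-status mapping; `flips`, that shape, and the
sample statuses are illustrative, not the repo's report format.

```python
def flips(before: dict, after: dict) -> dict:
    """Hypothetical helper: tasks present in both runs whose status changed."""
    shared = sorted(before.keys() & after.keys())
    return {t: (before[t], after[t]) for t in shared if before[t] != after[t]}


# Assumption: made-up statuses for illustration, not measured results.
before = {"F2": "FAIL", "F3": "PASS-SLOW", "R7": "PASS"}
after = {"F2": "FAIL", "F3": "PASS", "R7": "PASS"}
print(flips(before, after))  # {'F3': ('PASS-SLOW', 'PASS')}
```

It reports regressions as well as fixes, and those sessions are worth opening
first.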

Baseline numbers for F1 and R9 (the slow ones) are in
`evals/baseline_starter.json`, so you can skip those baseline runs.

## Using Claude Code in this workshop

Claude Code is here to help you iterate and, especially, to learn as you work.
The repo's `.claude/CLAUDE.md` tells it to explain-then-edit: it'll make the
change you ask for, but it'll show you the reasoning first.

Good prompts: *"explain the F1 transcript"*, *"count tool calls by name in
evals/reports/.../before.json"*, *"what does list_low_stock return and why
is that expensive?"*, *"diff LEGACY_PROMPT against the reorder-policy skill"*.
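
The tool-call count is small enough to sanity-check yourself. A minimal
sketch, assuming the transcript is a list of Messages API messages whose
content is a string or a list of blocks; how the eval reports store it may
differ, and `count_tool_calls` is a hypothetical name.

```python
from collections import Counter


def count_tool_calls(messages: list) -> Counter:
    """Hypothetical helper: tally tool_use blocks by tool name."""
    counts = Counter()
    for message in messages:
        content = message["content"]
        if isinstance(content, str):  # plain-text turns contain no tool calls
            continue
        counts.update(b["name"] for b in content if b.get("type") == "tool_use")
    return counts


# Assumption: a made-up, trimmed transcript (ids and inputs omitted).
transcript = [
    {"role": "user", "content": "Run the daily low-stock sweep."},
    {"role": "assistant", "content": [
        {"type": "text", "text": "Checking stock."},
        {"type": "tool_use", "name": "list_low_stock"},
        {"type": "tool_use", "name": "forecast_demand"},
    ]},
    {"role": "assistant", "content": [{"type": "tool_use", "name": "list_low_stock"}]},
]
print(count_tool_calls(transcript).most_common())
# [('list_low_stock', 2), ('forecast_demand', 1)]
```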

## The decision framework

```
        cheaper, weaker  ◀────────────────────────────▶  more power, more cost

        TOOL CALL              SKILL                   SUBAGENT
        one function,          instructions the         a separate agent with
        stateless,             agent reads on           its own context window
        deterministic          demand                   and its own goal
```

**Smell tests:**

- Tool returns >2k tokens? → code execution instead.
- Writing "always do X before Y" in the prompt? → skill.
- Subagent's output is one number? → it shouldn't be a subagent.
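
The three tests can be sketched as a triage function. The name `smell`, the
`kind` labels, and the regexes are the sketch's own; treat the result as a
prompt for judgment, not a verdict.

```python
import re

TOKEN_LIMIT = 2000      # the ">2k tokens" threshold
CHARS_PER_TOKEN = 2.5   # rough estimate for the current tokenizer, not a real count


def smell(kind: str, sample: str) -> str:
    """Hypothetical triage. `sample` is a typical output, or a prompt line."""
    if kind == "tool" and len(sample) / CHARS_PER_TOKEN > TOKEN_LIMIT:
        return "code-exec"
    if kind == "prompt" and re.search(r"\balways\b.*\bbefore\b", sample, re.I):
        return "skill"
    if kind == "subagent" and re.fullmatch(r"\s*-?\d+(\.\d+)?\s*", sample):
        return "not a subagent"
    return "keep"


dump = "SKU-0042,WH-EAST,17\n" * 500  # 10,000 chars, ~4,000 estimated tokens
print(smell("tool", dump))                                      # code-exec
print(smell("prompt", "Always check lead time before a PO."))   # skill
print(smell("subagent", "340"))                                 # not a subagent
```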

## The 30-minute build

You're editing **`agents/starter/agent.py`**. The TODO comments are
**questions, not instructions** — for each tool, decide: keep / code-exec /
skill / delete. Three cycles of *observe → diagnose → decide → verify*:

| Cycle | Observe | Diagnose with Claude Code | You decide | Verify |
|---|---|---|---|---|
| 1 | Ask Claude Code: "where does `LEGACY_PROMPT` duplicate `notify-templates/SKILL.md`?" | "What policy lives in both places?" | Swap to `SHORT_PROMPT`; enable `notify-templates` + `weekly-report` | `--task F3` (R9 also flips but takes ~8 min; skip it) |
| 2 | Run F1 (it's slow — 5+ min) | "Count tool calls in the F1 transcript by name" | Drop the data-dump tools; agent uses Bash over CSVs | `--task F1` |
| 3 | Run F2, find the confidence | "Where does the number get lost?" | Enable `forecasting`, drop `forecast_demand` — then decide how (or whether) a second agent gets involved | `--task F2,R7` |

`agents/before/` is the original (read-only, runs locally on the raw Messages
API). Your work goes in `starter/`. The table above is *one* decomposition —
if you see a different one, try it.
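
For a feel of what cycle 2 is after, here's a sketch of the kind of script an
agent might run through Bash instead of pulling rows into context one tool
call at a time. The sample rows and `low_stock` are the sketch's own. Each row
joins values the reorder-policy skill reads from separate files: `on_hand`
from `stock_levels.csv`, `reorder_point` from `products.csv`, and
`avg_daily_sales` (mean of `units_sold` over the last 14 days) from
`sales_history.csv`.

```python
import csv
import io

# Sample rows, already joined and inlined so the sketch runs as-is.
SAMPLE = """sku,warehouse,on_hand,reorder_point,avg_daily_sales
SKU-0113,WH-EAST,20,25,1
SKU-0007,WH-EAST,90,30,3
SKU-0042,WH-EAST,12,40,6
"""


def low_stock(csv_file, top: int = 10) -> list:
    """Rows below their reorder point, fewest days of cover first."""
    rows = []
    for row in csv.DictReader(csv_file):
        on_hand, sales = int(row["on_hand"]), float(row["avg_daily_sales"])
        if on_hand < int(row["reorder_point"]):
            cover = on_hand / sales if sales else float("inf")  # no sales: least urgent
            rows.append((cover, row["sku"], row["warehouse"]))
    return sorted(rows)[:top]


for cover, sku, warehouse in low_stock(io.StringIO(SAMPLE)):
    print(f"{sku} {warehouse} {cover:.1f}d")
# SKU-0042 WH-EAST 2.0d
# SKU-0113 WH-EAST 20.0d
```

The filtering and sorting happen in the sandbox, so only the short ranked
list reaches the model's context.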

## The 12 eval tasks

| ID | Task | Business outcome at stake |
|---|---|---|
| R1-R5 | Lookup · list · PO · lead times · adjust | Basic correctness on reads and writes |
| R6-R7 | Reorder rec · 14-day forecast | Order the right amount (routine) |
| R8 | Promo-month forecast | **Do we under-stock the promo?** |
| R9 | Weekly report | Leadership gets a usable report |
| **F1** | Daily low-stock sweep | **Does the top-seller stockout get caught — in time?** |
| **F2** | Promo reorder w/ forecast | **Can the buyer trust the recommendation?** |
| **F3** | Batch low-stock alerts | **What do 10 routine alerts cost us?** |

**Score** = (PASS + ½·PASS-SLOW) / 12. The reference range on the summary
line tells you whether your number is normal LLM variance or a real problem.
The **Why** column on failures is the thing to read.
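
A quick sketch of the formula applied to the baseline from Setup, assuming
the eight tasks not called out there all PASS (`score` is a hypothetical
helper, not the eval CLI's code):

```python
WEIGHTS = {"PASS": 1.0, "PASS-SLOW": 0.5, "FAIL": 0.0}


def score(statuses: list) -> float:
    """Hypothetical helper: (PASS + 0.5 * PASS-SLOW) / number of tasks."""
    return sum(WEIGHTS[s] for s in statuses) / len(statuses)


# F1, F2, R2 fail; F3 is slow. Assumption: the other eight tasks pass.
baseline = ["FAIL"] * 3 + ["PASS-SLOW"] + ["PASS"] * 8
print(f"{score(baseline):.0%}")  # 71%
```

One task moving between FAIL and PASS shifts the score by 1/12 ≈ 8.3 points,
so a single flaky task is enough to move your number noticeably.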

## What changed (measured)

| | Before | After |
|---|---|---|
| Score | 71% | 92% |
| F1 daily sweep | 488s · **102 tool calls** | ~100s · **3 scripts** |
| System prompt | 402 lines | 15 lines (+ 400 lines of skills, loaded on demand) |
| Hardcoded subagents | 3 | 0 (delegation is a runtime decision) |

(Ranges in `evals/reference_scores.json`; LLM variance is ±8pt per run.)

The knowledge didn't shrink — 402 prompt lines became 400 skill lines. The
difference is *when* they're in context.
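
A back-of-the-envelope sketch of that trade, assuming the 400 lines split
evenly across the 5 skills (the real files likely differ) and ignoring any
per-skill metadata; `lines_in_context` is a hypothetical name.

```python
PROMPT_BEFORE = 402  # always in context
PROMPT_AFTER = 15    # always in context
LINES_PER_SKILL = 400 // 5  # assumption: even split, 80 lines each


def lines_in_context(skills_loaded: int) -> int:
    """Hypothetical estimate of instruction lines the new agent carries."""
    return PROMPT_AFTER + skills_loaded * LINES_PER_SKILL


for n in (0, 1, 2, 5):
    print(n, lines_in_context(n), PROMPT_BEFORE)
# 0 15 402
# 1 95 402
# 2 175 402
# 5 415 402
```

The saving comes from tasks that need few skills; a task that loads all five
ends up roughly where the original prompt started.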

## What's in here

```
agents/before/           the original: raw Messages API, 402-line prompt (read-only)
agents/starter/          YOUR WORKING COPY: agent.py is the CMA config you edit
agents/cma.py            shared CMA helpers (deploy, run_session)
agents/sandbox_tools.py  the 12 legacy tools, uploaded as ./tools.py in the sandbox
.claude/skills/          the 5 skill files (400 lines total)
.claude/CLAUDE.md        tells Claude Code to explain-then-edit
evals/                   12 tasks + graders + CLI
data/                    simulated inventory CSVs (regenerate: `uv run seed`)
```

## A note on permissions

Your agent runs in a CMA sandbox — an isolated container per session with
the uploaded CSVs at `./data/` and no access to your machine. The agent has
`agent_toolset` (Bash, file R/W, Task) inside that sandbox. That's the
production-grade boundary; you don't need to gate Bash calls yourself. For
the local-Bash equivalent of the F1 pattern, see [Programmatic Tool
Calling](https://platform.claude.com/docs/en/agents-and-tools/tool-use/programmatic-tool-calling).
